# Privacy Counsel Plugin

In-house privacy counsel workflows: data processing agreement (DPA) review, data subject access request (DSAR) response drafting, privacy impact assessment (PIA) generation, and regulation-to-policy gap analysis. Built around a team practice profile learned from your actual privacy policy, DPA template, and a reference PIA.

**Every output is a draft for attorney review (cited, flagged, and gated), not a legal conclusion.** The plugin does the work: it reads the documents, applies your playbook, finds the issues, and drafts the memo. A lawyer reviews, verifies, and decides. Citations are tagged by source so you know which ones came from a research tool and which ones need checking. Privilege markers are applied conservatively so that nothing is waived by accident. Consequential actions (filing, sending, executing) are gated behind explicit confirmation.

## Who this is for

| Role | Primary workflows |
|---|---|
| **Privacy counsel** | DPA review, PIA sign-off, regulatory gap analysis |
| **Privacy program manager** | DSAR handling, PIA intake, vendor privacy review |
| **Product counsel** | PIA generation for launches |
| **Support / CS** | DSAR first-line response (with escalation) |

## First run: the cold-start interview

The plugin interviews you to learn whether you act as a controller or a processor, which regulations actually apply, and what you will and won't agree to in a DPA. It then reads three seed documents (your privacy policy, your DPA template, and one PIA you're happy with) to learn your real positions and house style.

Your configuration is stored at `~/.claude/plugins/config/claude-for-legal/privacy-legal/CLAUDE.md` and survives plugin updates.

```
/privacy-legal:cold-start-interview
```
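
To confirm the interview left a profile behind, you can check the configuration path directly. This is a minimal sketch: the path comes from this README, while `profile_status` and its three status strings are hypothetical names, not part of the plugin.

```python
from pathlib import Path

# Location given in this README, relative to the home directory.
PROFILE_RELPATH = Path(
    ".claude/plugins/config/claude-for-legal/privacy-legal/CLAUDE.md"
)


def profile_status(home: Path) -> str:
    """Hypothetical helper: report the state of the profile under `home`."""
    profile = home / PROFILE_RELPATH
    if not profile.is_file():
        return "missing"  # no file at the expected path
    if not profile.read_text(encoding="utf-8").strip():
        return "empty"  # file exists but holds only whitespace
    return "present"


if __name__ == "__main__":
    print(profile_status(Path.home()))
```

If this reports `missing` or `empty`, run the interview again.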

## Commands

| Command | What it does |
|---|---|
| `/privacy-legal:cold-start-interview` | Build your practice profile from an interview and three seed documents |
| `/privacy-legal:use-case-triage [activity]` | Does this need a PIA? Quick classification + conditions |
| `/privacy-legal:dpa-review [file]` | Review a DPA against your playbook (auto-detects direction) |
| `/privacy-legal:dsar-response` | Walk through a DSAR and draft the response |
| `/privacy-legal:pia-generation [feature]` | Generate a PIA in your house style |
| `/privacy-legal:reg-gap-analysis [regulation]` | Diff a new regulation against current policy and practice |
| `/privacy-legal:policy-monitor` | Run a weekly sweep for policy drift, or query a proposed new practice directly |
| `/privacy-legal:matter-workspace` | Manage matter workspaces (multi-client private practice only): new, list, switch, close, none |

## Skills

| Skill | Purpose |
|---|---|
| **cold-start-interview** | Writes CLAUDE.md from interview + seed docs |
| **use-case-triage** | Does this need a PIA or a data protection impact assessment (DPIA), or can it proceed? Policy conflict check + handoffs |
| **dpa-review** | Bi-directional (processor/controller) DPA term-by-term review |
| **dsar-response** | Identity verification → system walk → exemptions → response draft |
| **pia-generation** | PIA in house format, with policy consistency check |
| **reg-gap-analysis** | New regulation vs. current state, with a remediation plan |
| **policy-monitor** | Crawls outputs for practice drift; drafts policy language updates |
| **matter-workspace** | Create, list, switch, and close matter workspaces for multi-client practices; isolates each client/matter so context does not leak across them |

## Quick start

### 1. Setup

```
/privacy-legal:cold-start-interview
```

Have these ready: your public privacy policy URL, your standard DPA, and one reference PIA.

### 2. Triage a new feature or processing activity

```
/privacy-legal:use-case-triage "Marketing wants to use behavioral data for ad personalization"
```

Output: PROCEED / PIA REQUIRED / DPIA MANDATORY / STOP, plus a conditions table, a lawful basis question, and an offer to kick off the PIA in the same conversation.
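
One way to picture the four outcomes is as a ladder checked from most to least restrictive. The sketch below is illustrative only and is not the skill's logic. The outcome labels come from this README, and the three checks (privacy policy conflict, GDPR DPIA trigger, house trigger) come from the skill's output; the `Activity` field names, `triage`, and the ordering are assumptions. The DPIA branch mirrors the GDPR Article 35 test (processing likely to result in a high risk).

```python
from dataclasses import dataclass


@dataclass(frozen=True)
class Activity:
    # Hypothetical intake flags; a lawyer supplies the real judgment calls.
    direct_policy_conflict: bool = False
    gdpr_applies: bool = False
    likely_high_risk: bool = False
    house_trigger_met: bool = False


def triage(activity: Activity) -> str:
    """Hypothetical ladder: the first matching rule wins."""
    if activity.direct_policy_conflict:
        return "STOP"
    if activity.gdpr_applies and activity.likely_high_risk:
        return "DPIA MANDATORY"
    if activity.house_trigger_met:
        return "PIA REQUIRED"
    return "PROCEED"


print(triage(Activity(house_trigger_met=True)))  # PIA REQUIRED
```

Checking the strictest rule first means an activity that directly conflicts with the privacy policy never falls through to a softer outcome.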

### 3. Review a customer DPA

```
/privacy-legal:dpa-review customer-dpa.pdf
```

Output: the auto-detected direction, a term-by-term comparison against your playbook, proposed redlines, and a policy consistency check.
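
Direction matters because the same clause can be acceptable on one side of the table and not the other. A minimal sketch of that idea, assuming numeric terms: the term names, limits, `PLAYBOOK` layout, and `review` function are all hypothetical placeholders, not recommended positions or the plugin's format.

```python
# Hypothetical playbook: each term has a bound type and a placeholder limit.
PLAYBOOK = {
    # Processor side (customer DPA): defend operational flexibility.
    "processor": {
        "breach_notice_hours": ("min", 72),
        "subprocessor_notice_days": ("max", 30),
    },
    # Controller side (vendor DPA): protect the data.
    "controller": {
        "breach_notice_hours": ("max", 48),
        "subprocessor_notice_days": ("min", 30),
    },
}


def review(role: str, terms: dict) -> dict:
    """Compare each playbook term with the value found in the draft DPA."""
    findings = {}
    for term, (bound, limit) in PLAYBOOK[role].items():
        value = terms.get(term)
        if value is None:
            findings[term] = "missing"
            continue
        acceptable = value >= limit if bound == "min" else value <= limit
        findings[term] = "ok" if acceptable else f"redline to {limit}"
    return findings


draft = {"breach_notice_hours": 24, "subprocessor_notice_days": 30}
print(review("processor", draft)["breach_notice_hours"])   # redline to 72
print(review("controller", draft)["breach_notice_hours"])  # ok
```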

### 4. Handle a DSAR

```
/privacy-legal:dsar-response
```

Walks you through: classify → verify → locate → exemptions → draft. It uses the systems list stored in your configuration `CLAUDE.md`.
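
In this sequence, identity verification comes before the systems walk. The sequence can be sketched as follows, assuming the request has already been classified. The record shape, the `exempt` flag, and `draft_dsar_response` are hypothetical and do not reflect the skill's internals.

```python
def draft_dsar_response(request: dict, systems: dict) -> dict:
    """Hypothetical walk: classify, verify, locate, exemptions, draft."""
    kind = request["kind"]  # classify (assumed to be set at intake)

    # Verify: this step comes before locate in the walk.
    if not request["identity_verified"]:
        return {"status": "awaiting verification", "kind": kind}

    disclose, withhold = [], []
    for system, records in systems.items():  # locate
        for record in records:
            if record["subject"] != request["subject"]:
                continue
            # Exemptions: assumed to be a flag set by a reviewer.
            bucket = withhold if record.get("exempt") else disclose
            bucket.append((system, record["field"]))

    # Draft: the result is marked for review, nothing is sent.
    return {
        "status": "draft for attorney review",
        "kind": kind,
        "disclose": disclose,
        "withhold": withhold,
    }


# Made-up systems list and request, for illustration only.
systems = {
    "crm": [{"subject": "u1", "field": "email"}, {"subject": "u2", "field": "email"}],
    "legal": [{"subject": "u1", "field": "memo", "exempt": True}],
}
request = {"kind": "access", "subject": "u1", "identity_verified": True}
print(draft_dsar_response(request, systems))
```

Withheld items are kept in their own list so the reviewer can check each exemption rather than never seeing it.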

### 5. Generate a PIA for a new feature

```
/privacy-legal:pia-generation "Location sharing feature"
```

Intake questions → PIA in your house format → policy diff → conditions list.
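
The last two steps (policy diff, then conditions) can be pictured as a set difference. This is a rough sketch that assumes uses reduce to (data category, purpose) pairs; `launch_conditions`, the sample pairs, and the condition wording are hypothetical.

```python
def launch_conditions(feature_uses: set, policy_covers: set) -> list:
    """Hypothetical diff: one condition per use the policy does not cover."""
    uncovered = sorted(feature_uses - policy_covers)
    return [
        f"Update policy or drop use: {data} for {purpose}"
        for data, purpose in uncovered
    ]


# Made-up intake answers and policy coverage, for illustration only.
feature_uses = {("location", "sharing"), ("email", "account")}
policy_covers = {("email", "account")}

for condition in launch_conditions(feature_uses, policy_covers):
    print(condition)  # Update policy or drop use: location for sharing
```

Comparing pairs rather than bare data categories catches the case where data you already collect is put to a new purpose.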

## How it learns

Your practice profile at `~/.claude/plugins/config/claude-for-legal/privacy-legal/CLAUDE.md` isn't static; it improves as you use the plugin. Skills tell you when an output relied on a default you should tune. The `policy-monitor` skill watches for drift between your policy and your practice and proposes updates. To update the profile, re-run setup, edit the file directly, or tell a skill to record a new position.
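
The "flag the default, then record a position" loop can be sketched as a lookup with a fallback. The real profile is a markdown file; modeling it as a dictionary is a simplifying assumption, and `DEFAULTS`, `resolve`, and the `audit_rights` topic are hypothetical.

```python
# Hypothetical fallback positions, used only when the profile is silent.
DEFAULTS = {"audit_rights": "annual, on notice"}


def resolve(topic: str, profile: dict, notices: list) -> str:
    """Prefer the recorded position; otherwise use a default and log it."""
    if topic in profile:
        return profile[topic]
    notices.append(f"Used default for '{topic}': consider tuning it")
    return DEFAULTS[topic]


profile, notices = {}, []  # assumption: profile modeled as a dict
first = resolve("audit_rights", profile, notices)   # falls back, adds a notice
profile["audit_rights"] = "third-party report only"  # record a new position
second = resolve("audit_rights", profile, notices)  # no new notice
print(first, "|", second)
```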

## File structure

```
privacy-legal/
├── .claude-plugin/plugin.json
├── .mcp.json
├── CLAUDE.md
├── README.md
├── skills/
│   ├── cold-start-interview/
│   ├── use-case-triage/
│   ├── dpa-review/
│   ├── dsar-response/
│   ├── pia-generation/
│   ├── reg-gap-analysis/
│   ├── policy-monitor/
│   └── matter-workspace/
└── hooks/hooks.json
```

## Notes

- DPA review is bi-directional: the same skill handles customer DPAs (defend operational flexibility) and vendor DPAs (protect data). Direction is auto-detected where possible; otherwise the skill asks.
- The PIA format comes from your seed PIA. If you didn't provide one during setup, the skill falls back to a generic structure; re-run setup with a reference PIA to fix this.
- Gap analysis (`reg-gap-analysis`) handles incoming regulations, while `policy-monitor` handles internal practice drift. Different tools for different directions of change.
- The `policy-monitor` sweep requires an outputs folder (configured during setup). Direct-query mode works without one.
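
The last two notes can be sketched together: gaps and drift compare different things, and only the sweep depends on an outputs folder. This assumes obligations and practices reduce to plain labels; `gaps`, `drift`, `monitor_mode`, and the sample labels are hypothetical, not plugin functions.

```python
from typing import Optional


def gaps(required: set, current: set) -> list:
    """Hypothetical: what a new regulation requires that you don't yet cover."""
    return sorted(required - current)


def drift(observed: set, policy: set) -> list:
    """Hypothetical: what you do in practice that the policy doesn't describe."""
    return sorted(observed - policy)


def monitor_mode(outputs_dir: Optional[str], query: Optional[str]) -> str:
    """Hypothetical: a direct query needs no folder, a sweep does."""
    if query:
        return "direct-query"
    if not outputs_dir:
        raise ValueError("sweep needs an outputs folder: re-run setup")
    return "sweep"


policy = {"access", "deletion"}  # made-up labels
print(gaps({"access", "portability"}, policy))  # ['portability']
print(drift({"access", "profiling"}, policy))   # ['profiling']
```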
